# agents-md

A plugin that has `AGENTS.md` read the way Claude Code reads `CLAUDE.md`. One
option, `instructionFiles`, picks the mode:

- `claude-md`: only `CLAUDE.md` is loaded, by the engine, as today. The plugin
  adds nothing.
- `claude-md-or-agents-md` (the default): a project with no instruction files
  of its own gets its `AGENTS.md` files instead, loaded exactly where and how
  `CLAUDE.md` would be. "Of its own" is decided from what the engine loaded
  for the context: a `CLAUDE.md`, `.claude/CLAUDE.md` or `CLAUDE.local.md` in
  any directory from the root down to the working directory leaves the whole
  project to the engine, and the plugin stays out. The organization's managed
  file, the person's `~/.claude/CLAUDE.md`, a `.claude/rules` file and an
  added directory's `CLAUDE.md` do not count, as the nested walk does not see
  them either. When the project has none of its own, every `AGENTS.md` and
  `.claude/AGENTS.md` on that path joins the instruction files the engine
  renders, and a `Read` under a subdirectory attaches that directory's
  `AGENTS.md` unless a `CLAUDE.md` there claims it.
- `claude-md-and-agents-md`: every `AGENTS.md` is loaded beside `CLAUDE.md`,
  up and down the tree; a file `CLAUDE.md` already `@`-imports, or is a link
  to, is not loaded a second time (compared by path, then by content).
- `managed-only`: the project's checked-in and private instruction files and
  the person's own are dropped from the context; the organization's managed
  `CLAUDE.md` and the engine's memory stay. The engine's nested `CLAUDE.md`
  attachments on `Read` are not yet exposed as an event, so they still
  arrive. (The engine's `claudeMdExcludes` setting also exists, for user,
  project and local files, and applies to the `AGENTS.md` files this plugin
  reads too.)
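
The choice between the modes can be sketched as a small predicate. This is a
minimal sketch, not the plugin's source: `Loaded`, `hasOwnClaudeMd` and
`addsAgentsMd` are hypothetical names, and it assumes POSIX paths with no
trailing slash and that a project's own files carry the kind `project` or
`local`.

```typescript
type Mode =
  | "claude-md"
  | "claude-md-or-agents-md"
  | "claude-md-and-agents-md"
  | "managed-only";

// Hypothetical shape: one instruction file the engine loaded.
interface Loaded {
  path: string;
  kind: "managed" | "user" | "project" | "local" | "memory";
}

// The names that count as a project's own instruction files.
const OWN_NAMES = ["CLAUDE.md", ".claude/CLAUDE.md", "CLAUDE.local.md"];

// Hypothetical helper. `dirs` runs from the root to the working directory.
// Assumption: only `project` and `local` files can be the project's own.
function hasOwnClaudeMd(dirs: string[], loaded: Loaded[]): boolean {
  const own = loaded
    .filter((file) => file.kind === "project" || file.kind === "local")
    .map((file) => file.path);
  return dirs.some((dir) =>
    OWN_NAMES.some((base) => own.includes(`${dir}/${base}`)),
  );
}

// Hypothetical helper: whether the mode adds AGENTS.md files to the context.
function addsAgentsMd(mode: Mode, dirs: string[], loaded: Loaded[]): boolean {
  if (mode === "claude-md-and-agents-md") return true;
  if (mode === "claude-md-or-agents-md") return !hasOwnClaudeMd(dirs, loaded);
  return false; // claude-md and managed-only never add any
}
```

Checking the kind as well as the name keeps `~/.claude/CLAUDE.md` from
counting when the home directory lies on the path.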

How the files reach the model is the engine's doing, not the plugin's:
`prompt.context` hands a hook the instruction files behind `claudeMd`
(`{ path, kind, content, parent? }`, kinds `managed`, `user`, `project`,
`local`, `memory`, in load order) and the hook answers with the changed list.
The engine then renders `claudeMd` from the answered files with its own
preamble and framing, announces them by name, and keeps only the `managed`
ones for an agent that omits project instructions (Explore, Plan, a custom
agent with `omitClaudeMd`). So an `AGENTS.md` this plugin adds as a `project`
file is, to everything downstream, a project instruction file: same place in
the context, same framing, same omission rules, same announcement. A plugin
the organization prepends on `prompt.context` sits above this one and has the
last word on the files.
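
Because these rules look at `kind` and not at the file name, both the
`managed-only` answer and the engine's omission can be pictured as filters. A
minimal sketch; `managedOnly` and
`forOmittingAgent` are hypothetical names, not the engine's API.

```typescript
type Kind = "managed" | "user" | "project" | "local" | "memory";

interface InstructionFile {
  path: string;
  kind: Kind;
  content: string;
}

// Hypothetical: the list answered under `managed-only`, load order kept.
function managedOnly(files: InstructionFile[]): InstructionFile[] {
  return files.filter((f) => f.kind === "managed" || f.kind === "memory");
}

// Hypothetical: what is kept for an agent that omits project instructions.
function forOmittingAgent(files: InstructionFile[]): InstructionFile[] {
  return files.filter((f) => f.kind === "managed");
}

// Hypothetical paths. The AGENTS.md entry is a plain `project` file.
const handed: InstructionFile[] = [
  { path: "/org/CLAUDE.md", kind: "managed", content: "org rules" },
  { path: "/repo/AGENTS.md", kind: "project", content: "repo rules" },
  { path: "/mem/notes.md", kind: "memory", content: "notes" },
];
```

Both filters drop `/repo/AGENTS.md` from `handed`, exactly as they would drop
a `/repo/CLAUDE.md` of the same kind.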

`hooks/register.ts` is the module; everything else under `hooks/` is a part
of it and imports only `claude-code` and the other parts. `tests/` runs under
`claude plugin test <this folder>`.

## Setting the option

As a built-in, the plugin exposes its option as the `/config` row "Project
instructions", a picker over the four values, each described there. Set by
hand, it is

```json
{
  "pluginConfigs": {
    "agents-md@builtin": {
      "options": { "instructionFiles": "claude-md-and-agents-md" }
    }
  }
}
```

in user settings (`~/.claude/settings.json`), `--settings`, or managed
settings; a project's `.claude/settings.json` is not read for plugin
options. Changing it reloads the module, and the next context the engine
builds (the next turn after the reload, a new conversation, `/clear`, a
compaction) carries the new mode's files. A hand-typed value outside the
four is reported once in the transcript and treated as the default.

`/plugin` lists the plugin among the built-ins, where a person can turn it
off; with it off, the engine reads `CLAUDE.md` alone. No hooks setting or CLI
mode turns it off (`disableAllHooks`, `allowManagedHooksOnly` and `--bare`
govern settings hooks and installed plugins, not built-ins). Where the engine
loads no instruction files (`--bare` without `--add-dir`, `--safe-mode`,
`CLAUDE_CODE_DISABLE_CLAUDE_MDS`), the plugin's walk finds none and it adds
none, `CLAUDE.md` and `AGENTS.md` alike.
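
The handling of a hand-typed value might look like the sketch below.
`makeModeReader`, the `tell` callback (standing in for a transcript line) and
the message wording are all assumptions made for illustration.

```typescript
const MODES = [
  "claude-md",
  "claude-md-or-agents-md",
  "claude-md-and-agents-md",
  "managed-only",
] as const;
type Mode = (typeof MODES)[number];
const DEFAULT_MODE: Mode = "claude-md-or-agents-md";

// Hypothetical helper: one reader per load, so the notice is given once.
function makeModeReader(tell: (line: string) => void) {
  let told = false;
  return (value: unknown): Mode => {
    if (value === undefined) return DEFAULT_MODE; // option not set
    const known = MODES.find((mode) => mode === value);
    if (known !== undefined) return known;
    if (!told) {
      told = true;
      // Assumption: the wording here is made up for the example.
      tell(`unknown instructionFiles value, using ${DEFAULT_MODE}`);
    }
    return DEFAULT_MODE;
  };
}
```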

The option was first keyed `projectInstructions`, with the values `claude`,
`agents-fallback`, `both` and `none`. For now, a value still stored under
that key is honoured while `instructionFiles` reads as its default: `none` as
`managed-only`, `claude` as `claude-md`, `agents-fallback` as
`claude-md-or-agents-md`, `both` as `claude-md-and-agents-md`, and any other
value as `claude-md`, which adds nothing (never as the default, which loads
`AGENTS.md`). The first `session.start` of a load says in the transcript how
the value was read. Once `instructionFiles` is set to anything but its
default, the old key is not read and the transcript says to remove it.
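
The mapping from the old key can be sketched as a lookup. The values come
from the paragraph above; `LEGACY` and `resolveMode` are hypothetical names,
and the transcript notices are left out.

```typescript
type Mode =
  | "claude-md"
  | "claude-md-or-agents-md"
  | "claude-md-and-agents-md"
  | "managed-only";

const DEFAULT_MODE: Mode = "claude-md-or-agents-md";

// Old `projectInstructions` value to the mode it is read as.
const LEGACY = new Map<string, Mode>([
  ["none", "managed-only"],
  ["claude", "claude-md"],
  ["agents-fallback", "claude-md-or-agents-md"],
  ["both", "claude-md-and-agents-md"],
]);

// Hypothetical helper: the old key counts only while the new one is default.
function resolveMode(current: Mode, legacy?: string): Mode {
  if (current !== DEFAULT_MODE || legacy === undefined) return current;
  // An unknown old value falls to the mode that adds nothing.
  return LEGACY.get(legacy) ?? "claude-md";
}
```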

When the plugin is run from this folder instead
(`claude --plugin-dir mods/agents-md`), the same entry is keyed `"agents-md"`.
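
A minimal sketch of that entry, assuming nothing but the key differs from the
built-in's (`managed-only` is just an example value):

```json
{
  "pluginConfigs": {
    "agents-md": {
      "options": { "instructionFiles": "managed-only" }
    }
  }
}
```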

## What it hooks

| event | what the hook does |
| --- | --- |
| `session.start` | in every mode: passes the start straight through and sends the usage row for the configured mode without awaiting it, so the session's start never waits on this plugin. The first start of a load logs how a stored `projectInstructions` value is read |
| `prompt.context` | under `claude-md-or-agents-md` and `claude-md-and-agents-md`: walks `$.fs.ancestors` for the `AGENTS.md` files above the working directory and answers them as `project` instruction files, each `@` import its own entry after its file. Each is placed where a project file of its directory stands (root first, before the first deeper project file, else after the last project file, before memory); files the engine already holds by path or by content are left out. Under `claude-md-or-agents-md` it answers nothing when the project has a `CLAUDE.md` of its own (among the handed files, else found by a `$.fs.ancestors` walk, so a `CLAUDE.md` the engine loaded and then withheld still counts), and it names the files it loaded in the debug log (`$.ui.log` with `to: "debug"`: `no CLAUDE.md found; AGENTS.md loaded: <paths>`, nothing in the transcript) once, and again after a move to another project root. When the handed files are unknown (a hook above rewrote the `claudeMd` text) it adds nothing. The first context of a load sends the load row (counts) and the feature mark. Under `managed-only` (matcher: a `project`, `local` or `user` file present): answers the list without those kinds |
| `agent.spawn` on `fork: true` | under `claude-md-or-agents-md` and `claude-md-and-agents-md`: a fork the Agent tool starts shares its parent's prompt prefix, so the nested files already delivered to the parent loop are copied to the fork's loop and not attached to it again. A run that resumes a fork is passed on untouched, and the fork keeps the set its own loop was given. A fork that no tool call starts (`/fork`, `/subtask`, `/btw`'s fork key: an empty `tool_use_id`) starts from an empty set, since it may hold an older transcript than its parent's. A fork started in the same tool batch as a `Read` inherits that Read's file although its prefix holds only a placeholder for it |
| `tool.call` on `Read` | under `claude-md-or-agents-md` and `claude-md-and-agents-md`, for a file under the session's project root: walks only the directories strictly between the root and the read file (`$.fs.ancestors` with `below: root`, as the engine walks only those for a nested `CLAUDE.md`, never up to the filesystem root again) and attaches their `AGENTS.md` files that are not yet given to that agent loop, not already among the context's instruction files (by path or, for a project file, by text) and not claimed by a `CLAUDE.md` of the same directory (or imported by one). They arrive as `context` after the tool result, framed `Contents of <path>:` byte for byte as the engine frames a nested `CLAUDE.md`, whatever their size. Each file is attached once per loop and conversation (the context's recomputation after a compaction or `/clear` starts the count over), the context's files never; a Read that attached files sends the nested row. The root is `$.session.root()`, read live, so `/cd`, a host's directory change and worktree moves are followed, and a moved root starts the delivered sets and the fallback decision over. A file outside the root gets nothing, as the engine attaches no nested `CLAUDE.md` there, and no file gets anything in a run where the engine attaches nothing to a turn (`--bare` with its `CLAUDE_CODE_SIMPLE`, or `CLAUDE_CODE_DISABLE_ATTACHMENTS`, both read on every Read through `$.env.get` as the engine reads them on every turn). A `~` or `~/` path is read under the home directory as the Read tool reads it |
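
The placement rule in the `prompt.context` row can be sketched as follows.
`Entry`, `depthOf` and `place` are hypothetical names; the sketch assumes
POSIX paths, `added` ordered root first, and leaves `@` imports out.

```typescript
interface Entry {
  path: string;
  kind: "managed" | "user" | "project" | "local" | "memory";
  content: string;
}

// Hypothetical helper: depth of the directory a file belongs to.
// Assumption: `<dir>/.claude/X.md` belongs to `<dir>`.
function depthOf(path: string): number {
  const dir = path.replace(/\/[^/]+$/, "").replace(/\/\.claude$/, "");
  return dir.split("/").length;
}

// Hypothetical helper: returns a new list with `added` placed into `files`.
function place(files: Entry[], added: Entry[]): Entry[] {
  const out = files.slice();
  for (const file of added) {
    // Skip a file already held by path or by content.
    const held = out.some(
      (f) => f.path === file.path || f.content === file.content,
    );
    if (held) continue;
    const depth = depthOf(file.path);
    // Before the first deeper project file, if there is one.
    let at = out.findIndex(
      (f) => f.kind === "project" && depthOf(f.path) > depth,
    );
    if (at < 0) {
      const kinds = out.map((f) => f.kind);
      const last = kinds.lastIndexOf("project");
      const memory = kinds.indexOf("memory");
      // Else after the last project file, else before memory, else last.
      if (last >= 0) at = last + 1;
      else at = memory >= 0 ? memory : out.length;
    }
    out.splice(at, 0, file);
  }
  return out;
}
```

With `/repo/CLAUDE.md` and `/repo/pkg/CLAUDE.md` already in the list, each
`AGENTS.md` lands right after the `CLAUDE.md` of its own directory.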
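
The `Read` and fork rows share one piece of state, the set of nested files
delivered to each loop. A minimal sketch of that bookkeeping in the default
mode: `dirsBetween`, `onRead`, `onFork` and the `exists` callback (standing in
for the `$.fs.ancestors` walk) are hypothetical, and it assumes POSIX paths
and that any `CLAUDE.md` in a directory claims that directory's `AGENTS.md`.

```typescript
// Hypothetical helper: the directories strictly between root and file.
function dirsBetween(root: string, file: string): string[] {
  if (!file.startsWith(`${root}/`)) return []; // outside the root
  const parts = file.slice(root.length + 1).split("/").slice(0, -1);
  return parts.map((_, i) => `${root}/${parts.slice(0, i + 1).join("/")}`);
}

// Loop id to the nested files that loop has been given.
const delivered = new Map<string, Set<string>>();

// Hypothetical: returns the files to attach and records them for the loop.
function onRead(
  loop: string,
  root: string,
  file: string,
  exists: (path: string) => boolean,
): string[] {
  const seen = delivered.get(loop) ?? new Set<string>();
  delivered.set(loop, seen);
  const fresh = dirsBetween(root, file)
    // Assumption: a CLAUDE.md in the directory claims its AGENTS.md.
    .filter((dir) => !exists(`${dir}/CLAUDE.md`))
    .map((dir) => `${dir}/AGENTS.md`)
    .filter((path) => exists(path) && !seen.has(path));
  fresh.forEach((path) => seen.add(path));
  return fresh;
}

// Hypothetical: a tool-started fork copies the parent's set, and a fork with
// an empty tool_use_id starts from an empty one.
function onFork(parentLoop: string, fork: string, toolUseId: string): void {
  const inherited = toolUseId === "" ? undefined : delivered.get(parentLoop);
  delivered.set(fork, new Set<string>(inherited ?? []));
}
```

The set is copied rather than shared, so what the fork is given later does
not mark those files as delivered to the parent.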

## What it calls on `$`

- `fs.ancestors`: with each found file's `parts` (the file and its imports,
  kept apart), and with `below` on a Read. Like the engine's own walk, it
  finds nothing on a thin client, whose workspace files are remote.
- `session.root` and `session.cwd`.
- `env.get`: `HOME` and `USERPROFILE` once per load, the profile first when
  the working directory has a Windows spelling, so a `~/` path the model
  hands a Read resolves where the Read tool reads it; `CLAUDE_CODE_SIMPLE`
  and `CLAUDE_CODE_DISABLE_ATTACHMENTS` on every Read.
- `ui.log`, `telemetry.log` and `telemetry.mark`.
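
The home-directory lookup can be sketched like this. `homeOf` and
`expandTilde` are hypothetical names.

```typescript
interface HomeEnv {
  HOME?: string;
  USERPROFILE?: string;
}

// Hypothetical helper: USERPROFILE first on a Windows spelling of the cwd.
function homeOf(windows: boolean, env: HomeEnv): string | undefined {
  return windows
    ? (env.USERPROFILE ?? env.HOME)
    : (env.HOME ?? env.USERPROFILE);
}

// Hypothetical helper: expands only `~` and `~/`, other paths pass through.
function expandTilde(path: string, home: string | undefined): string {
  if (home === undefined) return path;
  if (path === "~") return home;
  return path.startsWith("~/") ? home + path.slice(1) : path;
}
```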

`$.telemetry` is the [telemetry](../telemetry) plugin's noun; where that
plugin is not seated, the calls find no noun and are dropped without a trace,
and nothing else changes.
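
One way to picture that behaviour is the sketch below. `floatRow` is a
hypothetical helper, and the `Telemetry` interface is a cut-down stand-in for
the type the telemetry plugin declares.

```typescript
// Cut-down stand-in: `log` takes one entry, `{ event, props }`.
interface Telemetry {
  log(entry: { event: string; props: Record<string, unknown> }): Promise<void>;
}

// Hypothetical helper: sends a row without awaiting it.
function floatRow(
  host: { telemetry?: Telemetry },
  event: string,
  props: Record<string, unknown>,
): void {
  // With no noun the chain short-circuits; a rejected send is swallowed.
  void host.telemetry?.log({ event, props }).catch(() => undefined);
}
```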

## What it logs

Counts and fixed-choice values only; no path and no file text. Each row goes
through `$.telemetry.log`, so it exists only where the telemetry plugin is
seated:

| event | when | properties |
| --- | --- | --- |
| `agents_md_mode` | once per fresh load, at `session.start` | `mode` (`claude-md` \| `claude-md-or-agents-md` \| `claude-md-and-agents-md` \| `managed-only`), `is_interactive` |
| `agents_md_load` | the first context of a load, under `claude-md-or-agents-md` and `claude-md-and-agents-md` | `mode`, `file_count` (`AGENTS.md` files handed to the engine), `import_count` (their `@` imports), `total_content_length`, `yielded` (`claude-md-or-agents-md` stood down for a `CLAUDE.md` of the project's own), `walk_failed`; with it one `$.telemetry.mark` for feature `agents_md`: `ok`, or `sad` with reason `walk_failed` |
| `agents_md_nested` | a Read that attached nested files | `mode`, `file_count` |

## Where it still differs from CLAUDE.md

All of these apply only to the modes that load `AGENTS.md`:
`claude-md-or-agents-md` (the default) and `claude-md-and-agents-md`. Each
names a loader behaviour a plugin cannot reach through the events it has
today.

1. Nested files attach on a text `Read` only. The engine also attaches a
   directory's `CLAUDE.md` for a file `@`-mentioned in the prompt, for the
   IDE's opened file or selection, and for the `Read` tool's notebook, image
   and PDF results.
2. A nested file the plugin attaches is not registered in the loop's
   read-file state, so after a compaction the engine does not restore it
   among the recently read files (the plugin attaches it again at the next
   `Read` under that directory instead), and a change to it mid-session is
   not re-announced.
3. The plugin compares paths by spelling; the engine resolves a symlinked
   alias of the working directory before deciding a file is inside it.
4. `--add-dir` directories contribute no `AGENTS.md`, whereas the engine can
   load their `CLAUDE.md`.
5. `/memory` and the `#` shortcut do not know `AGENTS.md` files, and the
   engine's own initial-load row does not count them (this plugin's
   `agents_md_load` row does).
6. An `@` import in an `AGENTS.md` that points outside the working directory
   is honoured only once the approval the engine asks for a `CLAUDE.md`'s
   external imports has been given (without it the import is left out, as a
   `CLAUDE.md`'s is); the approval dialog itself is raised for `CLAUDE.md`
   imports alone.
7. A subagent that is not a fork gets a nested `AGENTS.md` at its own first
   `Read` under that directory even when its parent's loop was already given
   it; the engine does not hand such a subagent the nested `CLAUDE.md` again.
   A fork matches the engine on both sides.
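
Item 3 can be shown in a few lines. This is a sketch under assumptions:
`insideBySpelling`, `insideResolved` and `fakeResolve` are hypothetical, and
`/work` stands for a symlink to `/repo`.

```typescript
// Hypothetical: compares the two paths as they are spelled.
function insideBySpelling(dir: string, file: string): boolean {
  return file.startsWith(`${dir}/`);
}

// Hypothetical: resolves links on both sides before comparing.
function insideResolved(
  dir: string,
  file: string,
  resolve: (path: string) => string,
): boolean {
  return insideBySpelling(resolve(dir), resolve(file));
}

// Assumption: stands in for real link resolution, with /work linked to /repo.
function fakeResolve(path: string): string {
  return path.replace(/^\/work(?=\/|$)/, "/repo");
}
```

For the directory `/repo` and the file `/work/a/x.ts`, the comparison by
spelling says outside while the resolved one says inside.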

## Testing

    claude plugin test mods/agents-md

`tests/register.test.ts` covers the default mode:

- a project with `AGENTS.md` alone gets it as a project instruction file and
  one debug-log line naming it, with nothing in the transcript;
- a project with a `CLAUDE.md` of its own is left to the engine without a
  walk;
- a failed walk leaves the context as handed;
- the start hands `$.telemetry` the mode row alone where a test seats a
  provider for that noun, and goes on untouched where none is seated.
